Claude for Education
4 articles
Get started with Claude for Education at your university (for Owners/Admins)
Use Claude for Education at your university
Set up the Claude LTI in Canvas by Instructure
Who owns and manages the data of my Claude for Education account?