Claude Code

Use Claude in your terminal to write, review, and ship code.

20 articles

Articles

Claude Code model configuration
Use Claude Code with your Pro, Max, or Ultra plan
Automated security reviews in Claude Code
Use Claude Code with your Team or Enterprise plan
Claude Code usage analytics
Manage API key environment variables in Claude Code
Claude Code FAQ
Use Claude Code in the cloud
Set up Code Review for Claude Code
Use Claude Code CLI with a screen reader

Collections

Launch guides (10 articles)