Connectors

Connect Claude to the tools and data sources your team already uses.

17 articles

Collections

General: 8 articles
Pre-Built Connectors: 8 articles
Custom Connectors: 1 article