API Docs
Release Notes
How to Get Support
Claude Desktop
8 articles
General
Install Claude Desktop
Deploy Claude Desktop for Windows
Deploy Claude Desktop for macOS
Enterprise configuration
Use quick entry with Claude Desktop on Mac
Desktop extensions
Enabling and using the desktop extension allowlist
Deploying enterprise-grade MCP servers with desktop extensions
Getting Started with Local MCP Servers on Claude Desktop