Identity management (SSO, JIT, SCIM)

Configure single sign-on, provisioning, and directory sync for your team.

15 articles

Articles

- Important considerations before enabling single sign-on (SSO) and JIT/SCIM provisioning
- Set up single sign-on (SSO)
- Set up JIT or SCIM provisioning
- Switch to a different Identity Provider (IdP)
- How SCIM sync works for Enterprise organizations

Collections

- Setup by identity provider (5 articles)
- Troubleshooting by identity provider (5 articles)