Claude in Chrome

Bring Claude into your browser to work alongside any page.

5 articles

Get started with Claude in Chrome
Claude in Chrome permissions guide
Use Claude in Chrome safely
Claude in Chrome admin controls
Claude in Chrome troubleshooting