Claude Cowork

Collaborate with Claude on shared workspaces and long-running tasks.

13 articles

Get started with Claude Cowork
Use Claude Cowork safely
Use Claude Cowork on web, desktop, and mobile
Use Claude Cowork on Team and Enterprise plans
Use the built-in browser in Claude Cowork
Set up browser use in Claude Cowork for Team and Enterprise plans
Use live artifacts in Claude Cowork
Schedule recurring tasks in Claude Cowork
What happened to Dispatch in Claude Cowork
Organize your tasks with projects in Claude Cowork
Let Claude use your computer in Cowork
Monitor Claude Cowork activity with OpenTelemetry
Claude Cowork and chat are one Claude