Claude

Get started with Claude across everyday conversations, projects, and files.

97 articles

Collections

Get started with Claude: 8 articles
Account management: 17 articles
Conversation management: 12 articles
Features and capabilities: 44 articles
Personalization and settings: 6 articles
Troubleshooting: 4 articles
Usage and limits: 6 articles