Privacy and legal
23 articles
Where can I learn more about Anthropic's privacy practices?
Business Associate Agreements (BAA) for Commercial Customers
What certifications has Anthropic obtained?
What is Anthropic’s policy for handling governmental requests for user information?
Why am I receiving an 'Output blocked by content filtering policy' error?
I think a user is infringing my copyright or other intellectual property. How do I report it?
How do I view and sign your Data Processing Addendum (DPA)?
Updates to our Acceptable Use Policy (now “Usage Policy”), Consumer Terms of Service, and Privacy Policy
Consumer Terms of Service Updates
Terms of Service Updates
Official Anthropic marketing email addresses
Reporting, Blocking, and Removing Content from Claude
Does Anthropic crawl data from the web, and how can site owners block the crawler?
Online Safety Contacts
Claude 4 Invite Sweepstakes Official Rules
Designated point of contact for users in the EU
Can I use my Outputs to train an AI model?
Report a Concern: Australian DIS Standard compliance
Unauthorized Anthropic stock sales and investment scams
Covered Models
Covered Models under a Business Associate Agreement (BAA)
Using Claude for Legal Work: Privilege, Confidentiality, and How to Think About Configuration
