Amazon Bedrock

Run Claude models through Amazon Bedrock.

6 articles

What is Amazon Bedrock?

How do I get access to Claude in Amazon Bedrock?

I use Claude in Amazon Bedrock. Who do I contact for customer support inquiries?

How do I learn more about Amazon and Anthropic’s strategic collaboration?

Where do I find Claude in Amazon Bedrock documentation?

What AWS Regions are Claude models available in Amazon Bedrock?