Claude API and Console

Build with the Claude API and manage keys, usage, and billing in the Console.

39 articles

Collections

Using the Claude API and Console (16 articles)
Claude API Usage and Best Practices (6 articles)
Pricing and Billing (5 articles)
Troubleshooting (5 articles)
API FAQ (4 articles)
API Prompt Design (3 articles)