Pro, Max, and Ultra plans

Compare paid plans, manage your subscription, and understand usage limits.

16 articles

Collections

General: 10 articles
Pro plan: 3 articles
Max plan: 2 articles
Ultra plan: 1 article