Claude Mobile apps

Take Claude with you on iOS and Android.

17 articles

Collections

General: 5 articles
Claude for iOS: 7 articles
Claude for Android: 5 articles