Team and Enterprise plans

Set up your workspace, add seats, and administer Claude across your organization.

96 articles

Collections

Plan overviews: 3 articles
Get started: 8 articles
Billing: 7 articles
Admin management: 38 articles
Analytics and usage: 6 articles
Capabilities: 12 articles
Security and compliance: 22 articles